# Connectors

## How tool references work

Plugin files use `~~category` as a placeholder for whatever tool the user connects in that category. For example, `~~design tool` might mean Figma, Sketch, or any other design tool with an MCP server.
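
One way to picture this is as text substitution. The following is a minimal sketch, assuming a hypothetical `resolve_placeholders` helper and a hypothetical `connected` map from category to tool name; the plugin host may interpret placeholders without any literal replacement step.

```python
import re


# Hypothetical helper for illustration, not part of any plugin API.
def resolve_placeholders(text: str, connected: dict[str, str]) -> str:
    """Replace each ~~category with the tool connected for that category."""
    if not connected:
        return text
    # Category names can contain spaces, so match the known names explicitly.
    # Longer names go first so a shorter name cannot shadow one it prefixes.
    names = sorted(connected, key=len, reverse=True)
    pattern = re.compile(r"~~(" + "|".join(map(re.escape, names)) + r")\b")
    # Placeholders with no connected tool do not match and are left as-is.
    return pattern.sub(lambda match: connected[match.group(1)], text)


# Assumption: an example workflow step, with only a design tool connected.
step = "Pull the mockup from ~~design tool and post it to ~~chat."
print(resolve_placeholders(step, {"design tool": "Figma"}))
# Pull the mockup from Figma and post it to ~~chat.
```

Passing `{"design tool": "Sketch"}` instead changes the output without touching the workflow text.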

Plugins are **tool-agnostic**: they describe workflows in terms of categories (design tool, project tracker, user feedback, etc.) rather than specific products. The `.mcp.json` file pre-configures specific MCP servers, but any MCP server in the same category works.
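
The sketch below shows why swapping one server for another in the same category leaves a workflow unaffected. It assumes that `.mcp.json` lists servers under a top-level `mcpServers` key; the server names, the `SERVER_CATEGORY` map, and `covered_categories` are hypothetical, and each server's settings are left empty.

```python
import json

# Hypothetical map from server name to the category it fills.
SERVER_CATEGORY = {"figma": "design tool", "sketch": "design tool", "slack": "chat"}


# Hypothetical helper for illustration, not part of any plugin API.
def covered_categories(mcp_json: str) -> set[str]:
    """Return the categories filled by the servers in a config string."""
    # Assumption: servers are listed under a top-level "mcpServers" key.
    servers = json.loads(mcp_json).get("mcpServers", {})
    # Servers with no known category are ignored.
    return {SERVER_CATEGORY[name] for name in servers if name in SERVER_CATEGORY}


# Server settings are omitted; only the names matter for this comparison.
default_config = '{"mcpServers": {"figma": {}, "slack": {}}}'
swapped_config = '{"mcpServers": {"sketch": {}, "slack": {}}}'
print(covered_categories(default_config) == covered_categories(swapped_config))  # True
```

Both configurations fill `design tool` and `chat`, so a workflow written against those two categories can use either one.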

## Connectors for this plugin

| Category | Placeholder | Included servers | Other options |
|----------|-------------|-----------------|---------------|
| Chat | `~~chat` | Slack | Microsoft Teams |
| Design tool | `~~design tool` | Figma | Sketch, Adobe XD, Framer |
| Knowledge base | `~~knowledge base` | Notion | Confluence, Guru, Coda |
| Project tracker | `~~project tracker` | Linear, Asana, Atlassian (Jira/Confluence) | Shortcut, ClickUp |
| User feedback | `~~user feedback` | Intercom | Productboard, Canny, UserVoice, Dovetail |
| Product analytics | `~~product analytics` | None | Amplitude, Mixpanel, Heap, FullStory |
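
The "Included servers" column tells you which placeholders need a server you connect yourself. A minimal sketch of that check, assuming a hypothetical `needs_user_server` helper and an example workflow string; the `INCLUDED` data is copied from the table.

```python
# Included servers per category, copied from the connectors table.
INCLUDED: dict[str, list[str]] = {
    "chat": ["Slack"],
    "design tool": ["Figma"],
    "knowledge base": ["Notion"],
    "project tracker": ["Linear", "Asana", "Atlassian"],
    "user feedback": ["Intercom"],
    "product analytics": [],
}


# Hypothetical helper for illustration, not part of any plugin API.
def needs_user_server(workflow: str) -> list[str]:
    """List the referenced categories that have no included server."""
    return [
        category
        for category, servers in INCLUDED.items()
        if f"~~{category}" in workflow and not servers
    ]


# Assumption: an example workflow step that references two categories.
workflow = "Compare ~~user feedback themes with ~~product analytics funnels."
print(needs_user_server(workflow))  # ['product analytics']
```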
