# Design Plugin

A design productivity plugin built primarily for [Cowork](https://claude.com/product/cowork), Anthropic's agentic desktop application, though it also works in Claude Code. It helps with design critique, design system management, UX writing, accessibility, research synthesis, and developer handoff. Any design team can use it: it works standalone with your input and is supercharged when you connect Figma and other tools.

## Installation

```bash
claude plugin marketplace add anthropics/knowledge-work-plugins
claude plugin install design@knowledge-work-plugins
```

## Commands

Explicit workflows you invoke with a slash command:

| Command | Description |
|---|---|
| `/critique` | Get structured design feedback on usability, visual hierarchy, accessibility, and consistency |
| `/design-system` | Audit, document, or extend your design system's components, tokens, and patterns |
| `/handoff` | Generate developer handoff specs with measurements, tokens, states, interactions, and edge cases |
| `/ux-copy` | Write or review UX copy such as microcopy, error messages, empty states, and onboarding flows |
| `/accessibility` | Run an accessibility audit covering WCAG compliance, color contrast, screen reader support, and keyboard navigation |
| `/research-synthesis` | Synthesize user research (interviews, surveys, usability tests) into actionable insights |

All commands work **standalone** (describe your design or paste screenshots) and get **supercharged** with Model Context Protocol (MCP) connectors.

## Skills

Domain knowledge Claude uses automatically when relevant:

| Skill | Description |
|---|---|
| `design-critique` | Evaluate designs for usability, visual hierarchy, consistency, and adherence to design principles |
| `design-system-management` | Manage design tokens, component libraries, and pattern documentation |
| `ux-writing` | Write microcopy that is clear, concise, consistent, and brand-aligned |
| `accessibility-review` | Audit designs and code for WCAG 2.1 AA compliance |
| `user-research` | Plan, conduct, and synthesize user research, including interviews, surveys, and usability testing |
| `design-handoff` | Create comprehensive developer handoff documentation from designs |

## Example Workflows

### Getting Design Feedback

```
/critique
```

Share a Figma link or screenshot, or describe your design. Get structured feedback on usability, visual hierarchy, consistency, and accessibility.

### Auditing Your Design System

```
/design-system audit
```

Claude reviews your component library for consistency, completeness, and naming conventions. Get a report with specific improvement recommendations.
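
To make "naming conventions" and "consistency" concrete, here is a minimal sketch of two checks such an audit might include: token names that break a convention, and tokens that duplicate another token's value. It is not the plugin's implementation. The `category.role[.variant]` convention, the `audit_tokens` helper, and the sample tokens are all hypothetical.

```python
import re

# Assumption: names are lowercase "category.role" or "category.role.variant".
TOKEN_PATTERN = re.compile(r"[a-z]+(\.[a-z0-9]+(-[a-z0-9]+)*){1,2}")


def audit_tokens(tokens: dict[str, str]) -> list[str]:
    """Hypothetical helper: report naming violations and duplicate values."""
    findings = []
    first_seen: dict[str, str] = {}  # normalized value -> first token using it
    for name, value in tokens.items():
        if not TOKEN_PATTERN.fullmatch(name):
            findings.append(f"naming: {name}")
        key = value.lower()  # so "#0055FF" and "#0055ff" compare equal
        if key in first_seen:
            findings.append(f"duplicate value: {name} matches {first_seen[key]}")
        else:
            first_seen[key] = name
    return findings


# Placeholder tokens for illustration only.
sample = {"color.primary": "#0055FF", "Color_Link": "#0055ff", "spacing.md": "16px"}
print(audit_tokens(sample))
# ['naming: Color_Link', 'duplicate value: Color_Link matches color.primary']
```

A duplicate value is not always a defect (it may be an intentional alias), so treat that finding as a prompt for review.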

### Writing UX Copy

```
/ux-copy error messages for payment flow
```

Get context-appropriate copy with tone guidance, alternatives, and localization notes.

### Developer Handoff

```
/handoff
```

Share a Figma link and get a complete spec: measurements, design tokens, component states, interaction notes, and edge cases.
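
As a rough picture of what those spec sections hold, the sketch below models them as a data structure and checks it for missing component states. The `HandoffSpec` class, its field names, the required-state list, and the button values are hypothetical; the command's actual output format may differ.

```python
from dataclasses import dataclass, field

# Assumption: every interactive component documents these states.
REQUIRED_STATES = ("default", "hover", "focus", "disabled")


@dataclass
class HandoffSpec:
    """Hypothetical model of one component's handoff spec."""

    component: str
    measurements_px: dict[str, int]
    tokens: dict[str, str]  # style property -> design token name
    states: list[str]
    interaction_notes: list[str] = field(default_factory=list)
    edge_cases: list[str] = field(default_factory=list)

    def missing_states(self) -> list[str]:
        """Return the required states this spec does not document."""
        return [s for s in REQUIRED_STATES if s not in self.states]


# Placeholder values for illustration only.
button = HandoffSpec(
    component="PrimaryButton",
    measurements_px={"height": 40, "padding_x": 16},
    tokens={"background": "color.primary"},
    states=["default", "hover"],
    edge_cases=["label wraps to two lines"],
)
print(button.missing_states())  # ['focus', 'disabled']
```

Referencing token names rather than raw values keeps the spec valid when a token's value changes.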

### Accessibility Check

```
/accessibility
```

Share a design or URL. Get a WCAG 2.1 AA compliance report listing specific issues, their severity, and remediation steps.
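
Color contrast is one criterion you can spot-check yourself. The sketch below applies the WCAG 2.1 relative luminance and contrast ratio formulas, with the AA minimums of 4.5:1 for normal text and 3:1 for large text. It assumes opaque six-digit sRGB hex colors, the function names are hypothetical, and it is not the plugin's own code.

```python
def relative_luminance(hex_color: str) -> float:
    """Hypothetical helper. Assumes an opaque "#RRGGBB" sRGB color."""
    digits = hex_color.lstrip("#")
    channels = [int(digits[i:i + 2], 16) / 255 for i in (0, 2, 4)]
    # Undo sRGB gamma encoding to get linear-light channel values.
    r, g, b = (
        c / 12.92 if c <= 0.04045 else ((c + 0.055) / 1.055) ** 2.4
        for c in channels
    )
    return 0.2126 * r + 0.7152 * g + 0.0722 * b


def contrast_ratio(fg: str, bg: str) -> float:
    """Return (lighter + 0.05) / (darker + 0.05), from 1 up to 21."""
    darker, lighter = sorted((relative_luminance(fg), relative_luminance(bg)))
    return (lighter + 0.05) / (darker + 0.05)


def passes_aa(fg: str, bg: str, large_text: bool = False) -> bool:
    """Compare the unrounded ratio against the AA text threshold."""
    return contrast_ratio(fg, bg) >= (3.0 if large_text else 4.5)


print(round(contrast_ratio("#777777", "#FFFFFF"), 2))    # 4.48
print(passes_aa("#777777", "#FFFFFF"))                   # False
print(passes_aa("#777777", "#FFFFFF", large_text=True))  # True
```

The comparison uses the unrounded ratio on purpose: 4.48 would round to 4.5 at one decimal place, yet it still falls short of the threshold.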

### Synthesizing Research

```
/research-synthesis
```

Upload interview transcripts, survey results, or usability test notes. Get themes, insights, and prioritized recommendations.
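
One simple way to prioritize themes, once notes are tagged, is to rank them by how many distinct participants raised each one. The sketch below shows that heuristic as an assumption, not as the command's method; `rank_themes` and the tagged notes are hypothetical.

```python
from collections import defaultdict


def rank_themes(notes: list[tuple[str, str]]) -> list[tuple[str, int]]:
    """Hypothetical helper. Assumes each note is (participant_id, theme)."""
    participants: defaultdict[str, set[str]] = defaultdict(set)
    for participant, theme in notes:
        participants[theme].add(participant)  # a set ignores repeat mentions
    counts = [(theme, len(ids)) for theme, ids in participants.items()]
    # Highest count first; ties are broken alphabetically.
    return sorted(counts, key=lambda item: (-item[1], item[0]))


# Placeholder notes for illustration only, not real research data.
notes = [
    ("p1", "navigation"),
    ("p1", "navigation"),
    ("p1", "navigation"),
    ("p1", "checkout"),
    ("p2", "checkout"),
]
print(rank_themes(notes))  # [('checkout', 2), ('navigation', 1)]
```

Counting participants instead of mentions keeps one vocal interviewee from dominating the ranking.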

## Standalone + Supercharged

Every command and skill works without any integrations; connecting a tool gives it direct access to your data:

| What You Can Do | Standalone | Supercharged With |
|-----------------|------------|-------------------|
| Design critique | Describe the design or share a screenshot | Figma MCP (pull designs directly) |
| Design system | Describe your system | Figma MCP (audit component library) |
| Handoff specs | Describe the design or share a screenshot | Figma MCP (exact measurements, tokens) |
| UX copy | Describe the context | Knowledge base (brand voice guidelines) |
| Accessibility | Describe the design or share a screenshot | Figma MCP, product analytics (real usage data) |
| Research synthesis | Paste transcripts | User feedback tools (pull raw data) |

## MCP Integrations

> If you see unfamiliar placeholders or need to check which tools are connected, see [CONNECTORS.md](CONNECTORS.md).

Connect your tools so Claude can work from your actual designs, feedback, and data:

| Category | Examples | What It Enables |
|---|---|---|
| **Design tool** | Figma | Pull designs, inspect components, access design tokens |
| **User feedback** | Intercom, Productboard | Raw feedback, feature requests, NPS data |
| **Project tracker** | Linear, Asana, Jira | Link designs to tickets, track implementation |
| **Knowledge base** | Notion | Brand guidelines, design principles, research repository |
| **Product analytics** | Amplitude, Mixpanel | Usage data for research synthesis and design decisions |

See [CONNECTORS.md](CONNECTORS.md) for the full list of supported integrations.
